Claude Academy
Quiz 1 of 1 · Building effective human-agent teams (beta)
Course quiz
Quiz · 4 min
The shift to multiplayer
Why multiplayer AI matters
What makes an agent a teammate
How is a multiplayer agent different from traditional AI tools?
What a strong human-agent team looks like
Getting your organization ready
Organizational checklist
Some practical ways to get started
Course quiz
Quiz
Completion badge