How is a multiplayer agent different from traditional AI tools?

Lesson 2 · 8 min

In this lesson

By the end, you’ll be able to:
  • Distinguish the capabilities of a multiplayer agent from a traditional chatbot
  • Identify the specific team norms that help multiplayer agents support your team effectively

Multiplayer agents have capabilities that single-player AI lacks: their own identity, their own memory, and context they can share across the team or with other agents. Together, these capabilities let humans and agents work toward a shared goal.

What a multiplayer agent is made of

One key distinction between a single-player agent and a multiplayer agent is identity. A single-player agent operates as an extension of you: it uses your credentials and knows what you know. A multiplayer agent operates as itself, so your team can decide together what it has access to and which tools it can use. Over time, everyone who works with it adds to its memory, and the context the team shares keeps it current.
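
One way to picture the difference is a minimal sketch in Python. It assumes that access can be modeled as a set of named scopes attached to an identity, and that memory is a list of notes tagged with who contributed them. The class names, people, scopes, and notes are all hypothetical and do not describe any particular product.

```python
from dataclasses import dataclass, field


# Assumption: every name, scope, and note in this sketch is hypothetical.
@dataclass
class Identity:
    name: str
    scopes: set[str]  # the resources this identity may use


@dataclass
class Agent:
    identity: Identity
    memory: list[tuple[str, str]] = field(default_factory=list)  # (author, note)

    def can_use(self, scope: str) -> bool:
        """Access depends only on the identity the agent acts under."""
        return scope in self.identity.scopes

    def remember(self, author: str, note: str) -> None:
        self.memory.append((author, note))

    def contributors(self) -> set[str]:
        """Everyone whose notes have been added to this agent's memory."""
        return {author for author, _ in self.memory}


# Single-player: the agent borrows Dana's identity and learns only from Dana.
dana = Identity("dana", {"dana-email", "team-docs"})
personal = Agent(identity=dana)
personal.remember("dana", "Prefers short summaries")

# Multiplayer: the agent has its own identity, with scopes the team chose.
teammate = Agent(identity=Identity("team-agent", {"team-docs", "issue-tracker"}))
teammate.remember("dana", "Beta ships in two weeks")
teammate.remember("lee", "Export feature is out of scope")

print(personal.can_use("dana-email"))   # True
print(teammate.can_use("dana-email"))   # False
print(sorted(teammate.contributors()))  # ['dana', 'lee']
```

In this sketch, the personal agent holds the same identity object as Dana, so any access Dana gains or loses changes for it too. The team agent's access changes only when someone edits its own scopes.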

Try it: take a capability away

The agent starts fully equipped. Switch off one capability at a time and see how the team's week changes.
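
The same experiment can be sketched in a few lines of Python, assuming an invented week: Dana tells the agent a goal on Monday, a decision lands in the team channel on Wednesday, and Lee asks the agent for a status update on Friday. The people, events, and function names are hypothetical, and the effect of each switch is a simplification.

```python
from dataclasses import dataclass, replace


@dataclass(frozen=True)
class Capabilities:
    own_identity: bool = True
    shared_memory: bool = True
    shared_context: bool = True


def friday_update(caps: Capabilities) -> dict:
    """Report who the Friday update is posted as and what the agent knows."""
    # Assumption: a hypothetical week with one conversation and one channel post.
    monday_conversation = ["goal: ship the beta"]       # Dana told the agent directly
    team_channel = ["decision: drop the export feature"]  # written in a shared space

    known = []
    if caps.shared_memory:
        known += monday_conversation  # recalled from an earlier conversation
    if caps.shared_context:
        known += team_channel  # read from where the team writes

    # Without its own identity, the agent acts under the requester's sign-in.
    posted_as = "team-agent" if caps.own_identity else "lee"
    return {"posted_as": posted_as, "knows": known}


full = Capabilities()
print("all on:", friday_update(full))
for name in ("own_identity", "shared_memory", "shared_context"):
    # replace() returns a copy with just this one capability switched off.
    print(f"{name} off:", friday_update(replace(full, **{name: False})))
```

Each switch removes something different in this toy week. Without its own identity, the update goes out under Lee's name. Without memory, Dana's goal has to be explained again. Without shared context, the agent misses the decision unless someone pastes it in.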

Key takeaways

  • A multiplayer agent has three key capabilities: its own identity and credentials, shared memory, and shared context.

Exercises

Tool or teammate?

Why? Identity, memory, and context are easy to overlook in a tool you already use.

  1. Pick one AI tool your team relies on. A chat assistant, a meeting notetaker, or the AI built into your documents all count.
  2. Paste the prompt below into an AI assistant, fill in the brackets, and answer its three questions.
  3. Note the smallest change it suggests.

My team relies on an AI tool: [name it and say what we use it for]. I want to figure out whether it is a personal tool or closer to a teammate. Ask me three questions, one at a time, and wait for each answer.

  1. Does it act under its own name and sign-in, or under mine?
  2. Does it remember our goals between conversations, or start fresh each time?
  3. Can it read what my team writes in our shared spaces, or only what I paste in?

Then tell me which it is today, what my team is probably re-explaining or losing because of that, and the smallest change that would move it one step toward teammate.

Lesson reflection

  • What tasks on your team would benefit from a shared set of instructions and context?
  • Which recent decision was made out loud and never written down?

What's next

Next: what human-agent teams look like in practice.