In this lesson

By the end, you'll be able to:

  • Identify the specific team norms that help multiplayer agents support your team effectively
  • Apply the four principles of healthy human-agent teams: clear roles, a written north star, gradual release, and the right information access

Before you bring in multiplayer AI, take an honest look at how ready your team is.

Five questions to assess your team's readiness for multiplayer AI

Before you bring agents into the team's work, check five things:

  • Is the information people and agents need open and searchable, rather than sitting in private documents and DMs?
  • Is it written down who owns what, agents included?
  • Does every teammate, agents included, have the tools for the job?
  • Can an agent's key work be checked by a rubric, a test, or a second agent before a person sees it?
  • Is there a written north star everyone can point to?

Knowing where your team stands on each question helps you plan a successful multiplayer AI launch in your organization.

Try it: how ready is your team?

Rate five statements about your team. Your answers build a prompt you can take to Claude to turn the gaps into a plan.
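
One way ratings could become a prompt is sketched here in Python. This is a minimal illustration, not the exercise's own logic: the statement wording is paraphrased from the five questions, and the 1 to 5 scale, the gap threshold of 3, the prompt text, and the names `find_gaps` and `build_prompt` are all assumptions.

```python
# Assumption: statements paraphrase the five questions; keys are hypothetical.
STATEMENTS = {
    "open": "What people and agents need is open and searchable.",
    "owners": "It is written down who owns what, agents included.",
    "tools": "Every teammate, agents included, has the tools for the job.",
    "checks": "An agent's key work is checked before a person sees it.",
    "north_star": "There is a written north star everyone can point to.",
}


def find_gaps(ratings: dict[str, int], threshold: int = 3) -> list[str]:
    """Return the keys rated at or below the threshold, weakest first."""
    # Assumption: 1 means "not true for us" and 5 means "fully true".
    for key in STATEMENTS:
        if ratings.get(key) not in range(1, 6):
            raise ValueError(f"'{key}' needs a rating from 1 to 5")
    gaps = [key for key in STATEMENTS if ratings[key] <= threshold]
    return sorted(gaps, key=lambda key: ratings[key])


def build_prompt(ratings: dict[str, int]) -> str:
    """Turn the ratings into a planning prompt (hypothetical wording)."""
    gaps = find_gaps(ratings)
    if not gaps:
        return "Our team rated itself well on all five areas. What might we be missing?"
    lines = ["Our team is preparing for multiplayer AI. Our weakest areas are:"]
    lines += [f"- {STATEMENTS[key]} (rated {ratings[key]}/5)" for key in gaps]
    lines.append("Help us turn these gaps into a plan, starting with the first.")
    return "\n".join(lines)


# Made-up ratings, for illustration only.
example = {"open": 2, "owners": 4, "tools": 3, "checks": 1, "north_star": 5}
print(build_prompt(example))
```

Listing the weakest area first is a design choice: it steers the plan toward the biggest gap instead of spreading effort evenly across all five.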

Key takeaways

  • Open and searchable. If most of your team's work lives in private documents and DMs, agents will struggle to stay up to date.
  • Clear owners, agents included. Without role clarity, work gets duplicated.
  • The right tools for every teammate. An agent without access produces shallow work, guesses, or makes mistakes.
  • A check before a person sees the work. Review by a rubric, a test, or a second agent cuts the time it takes to finalize an agent's work.
  • A north star everyone can point to. Without a clear goal, neither people nor agents can be proactive about what's needed next.
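
To make the idea of a check before a person sees the work concrete, here is a minimal sketch of a rubric used as a gate. The rubric items, the 200-word limit, and the name `route_draft` are hypothetical; a real team would write its own criteria, and any check could instead run a test or call a second agent.

```python
from typing import Callable

# A check takes the agent's draft and reports whether it passes.
Check = Callable[[str], bool]

# Hypothetical rubric for a status update; replace with your team's criteria.
RUBRIC: dict[str, Check] = {
    "names an owner": lambda draft: "owner:" in draft.lower(),
    "states a next step": lambda draft: "next step:" in draft.lower(),
    "stays within 200 words": lambda draft: len(draft.split()) <= 200,
}


def route_draft(draft: str, rubric: dict[str, Check]) -> tuple[str, list[str]]:
    """Return who sees the draft next, plus the rubric items it failed."""
    failed = [name for name, check in rubric.items() if not check(draft)]
    # Failed drafts go back to the agent; only passing drafts reach a person.
    return ("agent" if failed else "person"), failed


print(route_draft("Owner: research agent. Summary attached.", RUBRIC))
# prints ('agent', ['states a next step'])
```

Returning the failed items, rather than a bare pass or fail, gives the agent something specific to fix before the next attempt.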

Lesson reflection

  • Which of the five questions would your team disagree about most?
  • What is private by habit on your team that could be open on purpose?

What's next

You now know how to prepare your team. Next: how teams start small.