A short checklist for your first two weeks, with links to go deeper. Start soon, but start small.
Getting started checklist
- Pick one collaboration space, three to five people, and one agent.
  Start with a small team that has a project to complete together. Teams that already trust each other work best for early experiments.
- Configure a multiplayer agent.
  There are many ways to do this. The most common are Claude Tag and the Claude Managed Agents API.
- Make all the ways the team works open and shared by default.
  If a decision happens in a meeting or a DM, someone posts it the same day. For an agent, if it isn't written down and accessible, it doesn't exist. Read more: Why working in public matters.
- Write the roster, agents included.
  List every recurring job and give each job one owner. Ask the agent to propose the list from what it can read, then let people decide. Read more: Defined roles with the right tools.
- Write down the north star and pin it where the agent can read it.
  A north star is an ambitious, measurable goal. People set the north star, and agents help work towards it.
- Give the agent one visible job first.
  A morning briefing shared with the entire team is a great task to start with. For the first few days, a person should review the briefing and give the agent feedback on how useful it was. Read more: How Slack's teams started.
- Build checks that agents can use.
  For every task you ask an agent to do, give it a rubric for what "passing" looks like. This is the fastest way to grow trust between humans and agents.
- Extend trust a step at a time, per kind of task.
  After the agent has handled one kind of task well several times in a row, widen what it may do on that task. Read more: Build trust over time.
- Teach the agent your way of working.
  When you explain the same thing twice, turn it into written instructions for the agent. Tutorial: teach Claude your way of working using skills.
- Use a weekly retro to improve your process.
  At the end of every week, have agents and humans share what's working and what needs adjusting. Ask the agents on your team to save these notes so other agents can use them later.
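
If your team likes to see things in code, here is a minimal sketch of how two checklist items, building checks and extending trust per kind of task, might fit together. Everything specific in it is an assumption for illustration: the rubric items, the three trust levels, the streak of three passes, and the names `failed_checks` and `TrustLedger` are hypothetical and are not part of any Claude product or API.

```python
from dataclasses import dataclass, field
from typing import Callable

# Hypothetical rubric for a morning briefing: each item is a pass/fail check.
BRIEFING_RUBRIC: dict[str, Callable[[str], bool]] = {
    "mentions the north star": lambda text: "north star" in text.lower(),
    "names an owner": lambda text: "owner:" in text.lower(),
    "stays under 200 words": lambda text: len(text.split()) < 200,
}

# Assumed trust levels, from narrowest to widest scope.
TRUST_LEVELS = ["draft for review", "post, then review", "post on its own"]
STREAK_NEEDED = 3  # Assumption: "several times in a row" means three.


def failed_checks(output: str, rubric: dict[str, Callable[[str], bool]]) -> list[str]:
    """Return the names of the rubric items the output did not meet."""
    return [name for name, check in rubric.items() if not check(output)]


@dataclass
class TrustLedger:
    """Hypothetical helper that tracks trust separately for each kind of task."""

    level: dict[str, int] = field(default_factory=dict)
    streak: dict[str, int] = field(default_factory=dict)

    def record(self, task: str, passed: bool) -> str:
        """Log one result and return the suggested trust level for that task."""
        # A miss resets the streak but does not lower the current level.
        self.streak[task] = self.streak.get(task, 0) + 1 if passed else 0
        if self.streak[task] >= STREAK_NEEDED:
            # Widen scope by one step only, then start counting again.
            current = self.level.get(task, 0)
            self.level[task] = min(current + 1, len(TRUST_LEVELS) - 1)
            self.streak[task] = 0
        return TRUST_LEVELS[self.level.get(task, 0)]


if __name__ == "__main__":
    ledger = TrustLedger()
    briefing = "North star: ship the pilot. Owner: the design team."
    for _ in range(STREAK_NEEDED):
        passed = not failed_checks(briefing, BRIEFING_RUBRIC)
        print(ledger.record("morning briefing", passed))
```

Because the ledger is keyed by task, a good run of briefings widens the agent's scope on briefings only. Treat the returned level as a suggestion for the people on the team to confirm.
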
Go deeper
- Building effective human-agent teams
  The post this course is built on: the four practices and the five readiness questions.
- Turning conversation into knowledge: how Slack builds human-agent teams
  How one company's teams started small and grew trust.
- Academy course: AI Capabilities and Limitations
  A working picture of what the models behind these agents can and cannot do.
- Academy course: AI Fluency: Framework & Foundations
  The habits of working well with AI that every teammate brings to the shared room.
- Academy course: Introduction to agent skills
  For engineering teams: how written skills let an agent reuse your team's ways of working.
- Docs: Claude Code in Slack
  For engineering teams: an agent that works from your team's Slack channels.
- Docs: Agent Skills overview
  The technical reference behind skills, for whoever sets the agent up.
- Academy tutorial: What is Claude Managed Agents?
  For whoever will build your team's agent: a four-minute look at how Claude can run an agent with its own tools and memory.
What's next
Congratulations, you've explored what it takes to build a healthy human-agent team. Most of these practices were healthy team habits long before agents, but agents make them costlier to skip. Check your learning in the next lesson with a short quiz.