In this lesson

By the end, you’ll be able to:
  • Apply the four principles of healthy human-agent teams: clear roles, a written north star, gradual release, and the right information access
  • Explain how work changes when your team moves from single-player AI to multiplayer AI

The best human-agent teams choose their practices and norms deliberately.

A human-agent team in action

The best human-agent teams have clear roles, a written north star, the right information access, and trust built through the gradual release of autonomy. All four also help teams without agents, but adding agents makes them more important. Human-agent teams tend to complete tasks at a higher rate, so misalignment and errors also cost more. That is why it is critical to put these foundations in place before the work starts.

Try it: run your own launch

The north star is set. Decide who does each job and see how the week goes.

Key takeaways

  • Work in public and give agents broad context. For an agent, if it isn't written down and accessible, it doesn't exist.
  • Give every human and agent a defined role and the right tools for the job. Keep one roster, one set of artifacts, and one working space, and apply human judgment to the most important decisions.
  • Set a north star to make agents more proactive. Humans always set it. An agent that knows the goal can bring the team useful work that advances it.
  • Build trust over time. Grant autonomy in proportion to demonstrated reliability, then expand it deliberately.

Exercises

Draft your roster

Why? Your own team has the same kinds of jobs you assigned in the launch activity.

  1. Name a project starting soon and the people on it.
  2. Copy the prompt below and fill in the brackets.
  3. Mark one job you would not hand to an agent yet.

Here's my team and a project we're starting: [team members and what each is good at; the project and its deadline]. Propose a roster for a human-agent team that includes one shared AI agent like you. For each job, say who leads (a named person or the agent) and who drafts or prepares. Add how often it runs and how the work gets checked.

Keep every decision that needs judgment with a person and say which ones those are. Finish with the one-sentence north star you think this team is working toward, so I can correct it.

Lesson reflection

  • Which recurring job on your team has no clear owner today?
  • Who on your team would say yes or no to an agent's unrequested proposal?

What's next

Five questions that tell you whether your organization is ready for a team like this.