In this lesson

By the end, you’ll be able to:
  • Explain how work changes when your team moves from single-player AI to multiplayer AI
  • Identify the specific team norms that help multiplayer agents support your team effectively

Meet the Lantern team, a group about to launch a health tracker app. So far, they've been using AI in single-player mode, with each person working with AI on their own. See how that affects their work, especially as the team grows.

From super suit to shared room

Single-player AI is like putting on a super suit at work: it makes you faster at your own tasks, but information can easily get siloed. When a team's agents and humans work together in a shared space, that dynamic changes.

When someone asks AI to summarize the decisions from a meeting or update the calendar, every human and agent in the shared space can see the result.

Over time, this visible work becomes knowledge the team can build on, letting humans and agents work proactively toward a common goal.
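
Here is a minimal sketch of that difference, assuming a space is just a list of posts plus the set of members allowed to read it. `Space`, `context_for`, the member names, and the summary text are all hypothetical, not any product's API. The same meeting summary is posted once in a private chat and once in a shared room.

```python
from dataclasses import dataclass, field


@dataclass
class Space:
    """Hypothetical model of a space: who can read it and what was posted."""
    members: set
    posts: list = field(default_factory=list)


def context_for(member, spaces):
    """Hypothetical helper: every post this member can see, across all spaces."""
    return [post for space in spaces if member in space.members for post in space.posts]


# Made-up example content and member names.
summary = "Meeting decisions: beta ships after QA sign-off"

# Single-player: each person has a private chat with their own agent.
ana_chat = Space(members={"ana", "ana_agent"})
ben_chat = Space(members={"ben", "ben_agent"})
ana_chat.posts.append(summary)
private = [ana_chat, ben_chat]

# Multiplayer: humans and an agent share one room.
room = Space(members={"ana", "ben", "team_agent"})
room.posts.append(summary)
shared = [room]

print(context_for("ben", private))  # []
print(context_for("ben", shared))   # ['Meeting decisions: beta ships after QA sign-off']
```

In this toy model the summary is identical in both cases. Only the membership of the space changes, and that decides who can build on it.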

Try it: see the impact of moving from single-player AI to multiplayer AI

Drag the team size and switch how the team uses AI. Watch what gets duplicated.
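
You can also estimate the duplication with rough arithmetic. This sketch is not the model behind the interactive. It assumes the extreme case: everyone asks every recurring question once in single-player mode, and one shared answer covers everyone in multiplayer mode. The function name and the numbers are hypothetical.

```python
def duplicated_answers(team_size, questions, shared):
    """Hypothetical estimate of answers that repeat work already done."""
    # Assumption: single-player means one answer per person per question;
    # multiplayer means one shared answer per question.
    answers = questions if shared else team_size * questions
    # Each question needs one answer; anything beyond that is a repeat.
    return answers - questions


# Illustrative team sizes, with three recurring questions.
for size in (2, 5, 10):
    solo = duplicated_answers(size, questions=3, shared=False)
    team = duplicated_answers(size, questions=3, shared=True)
    print(f"team of {size}: single-player {solo}, multiplayer {team}")

# team of 2: single-player 3, multiplayer 0
# team of 5: single-player 12, multiplayer 0
# team of 10: single-player 27, multiplayer 0
```

Under these assumptions, each new teammate adds one repeat per recurring question in single-player mode. Real teams likely fall somewhere between the two extremes.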

Key takeaways

  • Single-player AI speeds up an individual, but it can also silo information from the team. Multiplayer AI ensures that humans and agents work side by side with shared context.
  • The faster a team grows, the more siloed context can hurt agent performance.
  • When agents and humans work together in a shared space, agents can be more proactive and personalized.

Exercises

Find your team's repeats

Why? You just watched repeat answers pile up on a made-up team. Now find yours.

  1. List three questions your team asks most weeks.
  2. Open the prompt below and paste in your list.
  3. Save the answer for the final lesson.

I lead a team of [number] people and today we each use AI on our own. Here are three questions that come up on our team most weeks: [paste your list].

For each one, ask me who else on the team probably asks it too, then describe what goes wrong when our answers differ. Finally, say what would change if one shared AI agent like you answered it once where everyone could see it. Keep it to a short table.

Lesson reflection

  • Where has single-player AI made you faster in a way the rest of your team never sees?
  • If an agent could see your team's shared space today, what would you want it to notice first?

What's next

Next: what a multiplayer agent is made of, part by part.